# Publish to the directory
Source: https://claude.com/docs/directory/publish

Submit a plugin or MCP connector to Anthropic's directory: the two submission kinds, who can submit, what review involves, and where to start.

The [directory](https://claude.ai/directory) is Anthropic's catalog of plugins and connectors that people browse inside Claude.

This page is for developers who have built a plugin, or the MCP server behind one, and want it listed. You can submit from any paid Claude plan without applying to a partner program first, and Anthropic checks each submission before it's listed.

If you're ready to submit, open the [developer portal](https://claude.ai/directory/manage) or jump to [Start a submission in the developer portal](#start-a-submission-in-the-developer-portal).

> [!NOTE]
>
> * If you're still deciding what goes in your plugin, see [Decide what to include in your plugin](/docs/connectors/building/what-to-build)
> * If you want to build a small example plugin and submit it, see [Build your first plugin](/docs/plugins/quickstart)
> * If you want to share a plugin without a public listing, use [your own marketplace](https://code.claude.com/docs/en/plugins/publish) for Claude Code or [roll it out to your whole organization](/docs/plugins/org-rollout)
> * If you came here from [Claude Marketplace](https://claude.com/marketplace), the website where you browse plugins, connectors, partner products, and service partners, you're in the right place: there's no separate Claude Marketplace submission, and you submit to the directory instead

## Before you submit to the directory

A directory listing is either a plugin bundle or an MCP connector. Two situations have their own section on this page:

* If you have a remote MCP server, see [Submit your plugin, and your MCP server as a connector](#submit-your-plugin-and-your-mcp-server-as-a-connector)
* If you submitted through the earlier Claude Console form, see [Move an earlier submission to the developer portal](#move-an-earlier-submission-to-the-developer-portal)

### Confirm you can submit to the directory

You submit from a claude.ai account, and the listing belongs to the organization you submit from. Before you start, confirm each of these:

* **Plan**: Pro, Max, Ultra, Team, or Enterprise. Free accounts can't submit
* **Role**: on Pro, Max, and Ultra, you submit from your own account and there's no role to check. On Team and Enterprise, an Owner can submit. On Enterprise, an Owner can also grant the **Directory** permission to other members through a custom role under [**Organization settings > Roles**](https://claude.ai/admin-settings/roles). If you aren't an Owner and don't have that permission, ask an Owner
* **Which organization**: for a plugin bundle, the first organization to submit a given repository folder holds that listing, and the portal refuses the same folder from any other organization. Submit from the organization that should own the listing long term
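
The plan and role rules combine differently for each plan, so it can help to see them as one check. This is a minimal sketch of those two rules only; the `can_submit` function and its parameters are hypothetical and aren't part of any Anthropic API.

```python
# Hypothetical helper that restates the plan and role rules on this page.
INDIVIDUAL_PLANS = {"Pro", "Max", "Ultra"}


def can_submit(
    plan: str, is_owner: bool = False, has_directory_permission: bool = False
) -> bool:
    """Return whether an account meets the plan and role rules for submitting."""
    if plan in INDIVIDUAL_PLANS:
        return True  # You submit from your own account, with no role to check.
    if plan == "Team":
        return is_owner  # Only an Owner can submit on Team.
    if plan == "Enterprise":
        # An Owner, or a member granted Directory through a custom role.
        return is_owner or has_directory_permission
    return False  # Free accounts, and any plan name not listed above.


print(can_submit("Enterprise", has_directory_permission=True))  # True
print(can_submit("Team"))  # False
```

The sketch leaves out the organization rule, because whether another organization already holds a repository folder is something only the portal can tell you.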

## Start a submission in the developer portal

You submit and maintain listings in the developer portal at [claude.ai/directory/manage](https://claude.ai/directory/manage).

To start a submission:

**1. Select Submit new**

In the developer portal at [claude.ai/directory/manage](https://claude.ai/directory/manage), select **Submit new**.

**2. Choose the submission type**

Under **What would you like to submit?**, choose **Plugin bundle** or **MCP connector**.

**3. Follow the checklist and submit pages**

Work through the checklist and submit pages for the type you chose:

* **Plugin bundle**: [Plugin pre-submission checklist](/docs/plugins/pre-submission-checklist), then [Submit a plugin](/docs/plugins/submit)
* **MCP connector**: [Connector pre-submission checklist](/docs/connectors/building/review-criteria), then [Submit a connector](/docs/connectors/building/submission)

## Submit your plugin, and your MCP server as a connector

A plugin bundle is the main thing you submit: one listing that packages whatever the plugin contains, whether that's skills, commands, agents, hooks, MCP server references, or any combination. If you also run the remote MCP server that the plugin points at, submit the server as its own MCP connector too. When you start a submission, the developer portal asks which kind you're submitting:

| | Plugin bundle | MCP connector |
| :- | :- | :- |
| What it is | A plugin folder with skills, commands, agents, hooks, and MCP server references | One remote MCP server that people connect to reach your app or data |
| Where it comes from | A GitHub repository, which must be public before the listing goes live | The server's URL, with no repository needed |
| How it's listed | As a plugin with all of its components | As a connector people connect to from the directory |
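
Because a bundle's repository must be public before the listing goes live, you may want to confirm its visibility from outside your GitHub account. One way is an unauthenticated request to GitHub's REST API, which returns 404 for a repository the caller can't see. This is a sketch of your own check, not how the directory verifies visibility; `repo_is_public` and its `opener` parameter are hypothetical names.

```python
import json
import urllib.error
import urllib.request


# Hypothetical helper; opener can be swapped out to run without a network.
def repo_is_public(owner: str, repo: str, opener=urllib.request.urlopen) -> bool:
    """Return whether an anonymous caller can see the repository as public."""
    request = urllib.request.Request(
        f"https://api.github.com/repos/{owner}/{repo}",
        headers={"Accept": "application/vnd.github+json"},
    )
    try:
        with opener(request, timeout=10) as response:
            return not json.load(response)["private"]
    except urllib.error.HTTPError as err:
        if err.code == 404:
            return False  # Private, or the owner/repo name doesn't exist.
        raise  # Rate limits and other errors say nothing about visibility.
```

Call it as `repo_is_public("your-org", "your-plugin-repo")` with your own names. A `False` result can also mean a typo in the name, since GitHub gives an anonymous caller the same 404 in both cases.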

If you have a remote MCP server, always submit it as an MCP connector, even when a plugin you're submitting already references it. Submitting the server as a connector gives your organization the connector's listing, its dashboard, and the option to pair it with your plugin:

* **The connector's listing**: you edit its details and its authentication configuration
* **The connector's dashboard**: it shows the server's health and usage by tool, which a plugin's **Usage** tab doesn't break out
* **Pairing with your plugin**: when the connector and a plugin bundle that references it are submitted from the same organization, you can pair the two listings

For your own product, make two submissions: the server as an MCP connector, then the plugin bundle whose skills teach Claude how to use it. Point the bundle's MCP server configuration at the same URL, so people who have both see one set of tools rather than two.
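
A quick check can confirm that the bundle and the connector use the same URL before you submit. This minimal sketch assumes the bundle's configuration is JSON with an `mcpServers` object whose remote entries have `type` and `url` fields, as in Claude Code's `.mcp.json` files; confirm the format against the plugin documentation. The server name, URL, and function name are hypothetical.

```python
import json

# Hypothetical URL: the one you give when you submit the MCP connector.
CONNECTOR_URL = "https://mcp.example.com/mcp"

# Assumed config shape: an mcpServers object keyed by server name.
config_text = json.dumps(
    {"mcpServers": {"example-app": {"type": "http", "url": CONNECTOR_URL}}},
    indent=2,
)


def references_connector(config_text: str, connector_url: str) -> bool:
    """Return whether any configured server uses exactly the connector's URL."""
    servers = json.loads(config_text).get("mcpServers", {})
    return any(server.get("url") == connector_url for server in servers.values())


print(references_connector(config_text, CONNECTOR_URL))  # True
print(references_connector(config_text, CONNECTOR_URL + "/"))  # False
```

The comparison is deliberately exact, so even a trailing slash counts as a mismatch. Keeping the two strings identical avoids depending on how URLs are matched.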

Desktop extension listings in the directory are deprecated, and the directory no longer accepts local MCP servers packaged as desktop extensions (MCPB). To distribute a local MCP server through the directory, include it in a plugin bundle. [Compare component support by app](/docs/plugins/platform-support#compare-component-support-by-app) shows where a plugin's local servers run.
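
Including a local server in a bundle usually means shipping its code in the plugin folder and adding a configuration entry that launches it. The sketch below writes the entry that the plugin pre-submission checklist gives for a Python server: a `.mcp.json` file at the plugin root, `command` and `args` fields that start the server with `uv run`, and the `${CLAUDE_PLUGIN_ROOT}` variable for the plugin's install path. The function, server name, and script path are hypothetical.

```python
import json
import tempfile
from pathlib import Path


# Hypothetical helper.
def add_local_server(plugin_dir: Path, name: str, script: str) -> Path:
    """Add a local Python server started with uv run, keeping any existing entries."""
    path = plugin_dir / ".mcp.json"
    config = json.loads(path.read_text(encoding="utf-8")) if path.exists() else {}
    # Written literally, so it's resolved wherever the plugin is installed.
    root = "${CLAUDE_PLUGIN_ROOT}"
    config.setdefault("mcpServers", {})[name] = {
        "command": "uv",
        # Keep the options in this order.
        "args": [
            "run",
            "--directory", root,
            "--project", root,
            "--frozen", "--isolated", "--no-dev", "--no-build", "--no-config", "--no-python-downloads",
            root + "/" + script,
        ],
    }
    path.write_text(json.dumps(config, indent=2) + "\n", encoding="utf-8")
    return path


# Try it in a throwaway folder standing in for the plugin folder.
with tempfile.TemporaryDirectory() as tmp:
    written = add_local_server(Path(tmp), "example-local", "servers/server.py")
    print(written.read_text(encoding="utf-8"))
```

Building the path from the plugin root, rather than hard-coding an absolute path from your machine, lets the same entry work for everyone who installs the bundle.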

Skills aren't a submission type on their own. Put them in a bundle.
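
The rules in this section reduce to a short decision about which submissions to make and in what order. This is a minimal sketch of that decision; `plan_submissions` and its parameters are hypothetical names.

```python
# Hypothetical helper that restates this section's submission rules.
def plan_submissions(
    remote_server: bool, local_server: bool, plugin_components: bool
) -> list[str]:
    """Return the submission types to make, in order.

    plugin_components covers skills, commands, agents, and hooks.
    """
    submissions = []
    if remote_server:
        # A remote server you run always gets its own connector, submitted first.
        submissions.append("MCP connector")
    if local_server or plugin_components:
        # Local servers and skills can only be listed inside a bundle.
        submissions.append("Plugin bundle")
    return submissions


# A product with a remote server plus skills that teach Claude to use it.
print(plan_submissions(True, False, True))  # ['MCP connector', 'Plugin bundle']
```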

## Prepare for review

Anthropic checks every submission before it's listed, and checks a plugin bundle again with each new version.

* **Plugin bundles**: every version gets automated validation and a security scan. The [plugin pre-submission checklist](/docs/plugins/pre-submission-checklist) lists what validation checks
* **MCP connectors**: every submission is scanned automatically for policy compliance and, by default, approved as a Community connector, which you then [publish](/docs/connectors/building/submission#after-you-submit). Anthropic may escalate a listing to Verified review, in which a reviewer tests each tool against the [connector pre-submission checklist](/docs/connectors/building/review-criteria)
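
Because every version of a bundle is validated, a small local check can catch simple mistakes before a commit reaches the directory. This sketch only confirms that each JSON file in the plugin folder parses; it isn't the directory's validation and doesn't replace the checklist. `find_invalid_json` and the sample files are hypothetical.

```python
import json
import tempfile
from pathlib import Path


# Hypothetical local check; it covers JSON syntax only.
def find_invalid_json(plugin_dir: Path) -> list[str]:
    """Return relative paths of .json files that fail to decode or parse."""
    invalid = []
    for path in sorted(plugin_dir.rglob("*.json")):
        if not path.is_file():
            continue
        try:
            json.loads(path.read_text(encoding="utf-8"))
        except (json.JSONDecodeError, UnicodeDecodeError):
            invalid.append(path.relative_to(plugin_dir).as_posix())
    return invalid


with tempfile.TemporaryDirectory() as tmp:
    root = Path(tmp)
    (root / "good.json").write_text('{"name": "example"}', encoding="utf-8")
    (root / "bad.json").write_text('{"name": "example",}', encoding="utf-8")
    print(find_invalid_json(root))  # ['bad.json']
```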

Every listing is subject to the [Anthropic Software Directory Terms](https://support.claude.com/en/articles/13145338-anthropic-software-directory-terms) and [Software Directory Policy](https://support.claude.com/en/articles/13145358-anthropic-software-directory-policy).

There's no separate application for the **Verified** label or for a listing's placement in the directory. Anthropic decides both, and [Connector verification](/docs/connectors/verification#list-your-own-connector) explains how a listing becomes Verified and what each label means to people installing it.

Review time isn't fixed. The portal shows your submission's current status, and [Track your directory submission](/docs/directory/submission-status) explains what each status means and who acts next.

You can request Verified status for your organization, which is separate from the label on a connector listing. Select **Help and appeals** on the **Submissions** page of the [developer portal](https://claude.ai/directory/manage), then select **Request verified**. A request requires a paid plan and a proven domain, and a person at Anthropic decides whether to grant it.

## Move an earlier submission to the developer portal

A listing you submitted before the developer portal existed stays as it is. Moving it to the portal gives you:

* New versions that the directory scans and, once they're published, serves to the people who have your plugin
* A status for each submission
* Usage figures for a published plugin

The earlier Claude Console form for plugin submissions is no longer supported. To move a submission you made through it, open [**Plugin submissions**](https://platform.claude.com/plugins/submissions) in the Claude Console:

* **A submission with a Withdraw button**: select **Withdraw**. Then submit the plugin again at [claude.ai/directory/manage](https://claude.ai/directory/manage) from a claude.ai account
* **A submission with no Withdraw button**: don't start a new submission in the developer portal. Instead, email `directory@anthropic.com` to have the existing one moved there. If you already saved a draft in the developer portal for the same repository and folder, [delete the draft](/docs/plugins/submit#withdraw-or-delist-a-plugin) first

Until the Console submission is withdrawn or moved, selecting **Submit for review** for the same repository and folder can fail with **Already submitted by another organization**.
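
The order of steps matters in both migration paths. This minimal sketch lists them for each case; `migration_steps` and its parameters are hypothetical, and the steps themselves are manual actions in the Console, the portal, or email.

```python
# Hypothetical helper that orders the manual steps described on this page.
def migration_steps(
    has_withdraw_button: bool, has_portal_draft: bool = False
) -> list[str]:
    """Return the ordered steps for moving a Console submission."""
    if has_withdraw_button:
        # Withdraw first, or the portal can refuse the new submission.
        return [
            "Select Withdraw in the Claude Console",
            "Submit the plugin again in the developer portal",
        ]
    steps = []
    if has_portal_draft:
        # A draft for the same repository and folder goes before the email.
        steps.append("Delete the draft in the developer portal")
    steps.append("Email directory@anthropic.com to have it moved")
    return steps


for step in migration_steps(has_withdraw_button=False, has_portal_draft=True):
    print(step)
```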

## What a listing gets you

A directory listing gives you:

* **One listing across Claude's apps**: you submit once, and the listing appears in each app that [supports what your plugin contains](/docs/plugins/platform-support)
* **One developer portal for the whole life of a listing**: at [claude.ai/directory/manage](https://claude.ai/directory/manage) you submit, follow each submission's status, publish new versions, see usage, and change or delist the listing. [Track your directory submission](/docs/directory/submission-status) explains each status
* **Updates without resubmitting**: after the first submission, you keep the listing current by merging to the tracked branch as part of your normal release process. The directory picks up each commit, scans it, and, once it's published, serves it to the people who have your plugin. [Update a published plugin](/docs/plugins/submit#update-a-published-plugin) covers the steps
* **Usage figures**: a published plugin's **Usage** tab shows installs, versions, how often each skill and MCP server runs, and error rates. A listed connector has a dashboard with server health and usage by tool. [Track published plugin usage](/docs/connectors/building/after-publishing#track-published-plugin-usage) covers plugins, and [Manage your directory listing](/docs/connectors/building/managing-your-listing) covers connectors
* **Sign-up from Claude**: for a Verified MCP connector, you can [add Claude as a sign-in option](/docs/connectors/building/sign-in-with-claude), so that people can sign up for your product while they connect
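
Merging a commit to the tracked branch doesn't by itself change what people receive: the commit is scanned and must be published first. This sketch models that, assuming people stay on the most recent published commit until a newer one is published. The `Commit` type, its fields, and the commit IDs are hypothetical.

```python
from dataclasses import dataclass
from typing import Optional


@dataclass
class Commit:
    """Hypothetical record of one commit on the tracked branch."""

    sha: str
    scanned: bool = False
    published: bool = False


def served_commit(history: list[Commit]) -> Optional[str]:
    """Return the newest scanned and published commit; history is oldest first."""
    # Assumption: newer unpublished commits don't displace the served version.
    for commit in reversed(history):
        if commit.scanned and commit.published:
            return commit.sha
    return None  # Nothing has been published yet.


history = [
    Commit("aaa111", scanned=True, published=True),
    Commit("bbb222", scanned=True),  # Scanned, not yet published.
    Commit("ccc333"),  # Just merged.
]
print(served_commit(history))  # aaa111
```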

## Next steps

These pages cover building and submitting your first plugin, then maintaining the listing from the same portal after it's published:

* [Build your first plugin](/docs/plugins/quickstart): build a small example plugin and submit it to the directory
* [Track your submission](/docs/directory/submission-status): check what your submission's status means and who acts next
* [After publishing](/docs/connectors/building/after-publishing): update your server or plugin, and delist
* [Track published plugin usage](/docs/connectors/building/after-publishing#track-published-plugin-usage): see installs, versions, runs, and error rates on the plugin's **Usage** tab
* [Manage your directory listing](/docs/connectors/building/managing-your-listing): for an MCP connector, check health and usage metrics and edit the listing