# Track your directory submission
Source: https://claude.com/docs/directory/submission-status

Look up the status the developer portal shows for a plugin bundle or MCP connector submission: what it means, who acts next, and who to contact.

After you submit to the directory, the developer portal at [claude.ai/directory/manage](https://claude.ai/directory/manage) shows one status for each submission. The status tells you whether Anthropic is working on the submission, whether it's waiting on you, or whether it's live.

This page is for anyone with a submission in the portal. There's no fixed review time.

> [!NOTE]
>
> If you haven't submitted yet, see [Publish to the directory](/docs/directory/publish).

Find your status in the table for your submission's kind: [plugin bundle](#plugin-bundle-statuses) or [MCP connector](#mcp-connector-statuses). If nothing is waiting on you and you still need an answer, see [Contact Anthropic about a submission](#contact-anthropic-about-a-submission).

## Plugin bundle statuses

Open the plugin from **Submissions** in the developer portal. The status appears next to the plugin's name, and the card under it says what happens next.

| Status | What it means | Who acts next |
| :- | :- | :- |
| **Draft** | Nothing has been sent to Anthropic yet | You. Select **Continue submission**. |
| **Scanning** | You submitted, and the security scan is waiting to start or running. If a scan attempt fails on Anthropic's side or GitHub's, the directory retries it. | Anthropic. There's nothing to do on your side. |
| **Needs changes** | The newest version didn't pass, or the scanner couldn't fetch or accept the plugin. The plugin's page names what to change. | You. [Fix a failed version](/docs/plugins/submit#fix-a-failed-version) covers pushing a fix and resubmitting. |
| **In review** | An Anthropic reviewer is checking the listing. When the version was held, the card names the category it's held for. The reviewer's decision appears on the plugin's page. | Anthropic |
| **Approved** | The version passed, but it isn't live yet. The card says who publishes it: an Anthropic reviewer, you, or the directory automatically. | Whoever the card names. [Publish a passing version](/docs/plugins/submit#publish-a-passing-version) explains the publish settings. |
| **Published** | A version is live in the directory. The card also says what is happening with any newer version, such as being scanned, waiting with a reviewer, or not passing. A newer version that doesn't pass leaves the published one unaffected. | Nobody, unless the card names a newer version that needs changes |
| **Not live yet** | The submission is marked published, but nothing is listed yet. The directory team has to list it. | Anthropic |
| **Delisted** | The plugin isn't visible in the directory. Select **Relist plugin** to ask for it back. | You, if you want it listed again |
| **Withdrawn** | Nothing is under review or listed | Nobody |

**Approved** doesn't mean people can install the plugin. A plugin is installable only once its status is **Published**.
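
If you track several submissions in your own notes or scripts, the plugin table reduces to a small lookup. This is a minimal sketch, not a portal API: the names `PLUGIN_NEXT_ACTOR`, `next_actor`, `is_installable`, and `newer_version_needs_changes` are hypothetical, and you would copy the status from the portal yourself. It also assumes that you act next when a published plugin's card names a newer version that needs changes.

```python
# Hypothetical model of the plugin bundle status table. Not a portal API.
PLUGIN_NEXT_ACTOR = {
    "Draft": "you",
    "Scanning": "anthropic",
    "Needs changes": "you",
    "In review": "anthropic",
    "Approved": "named on card",  # a reviewer, you, or the directory
    "Published": "nobody",
    "Not live yet": "anthropic",
    "Delisted": "you",  # only if you want it listed again
    "Withdrawn": "nobody",
}


def next_actor(status: str, newer_version_needs_changes: bool = False) -> str:
    """Return who acts next for a status copied from the portal."""
    # Assumption: a newer version that needs changes is yours to fix.
    if status == "Published" and newer_version_needs_changes:
        return "you"
    return PLUGIN_NEXT_ACTOR[status]


def is_installable(status: str) -> bool:
    """A plugin is installable only once its status is Published."""
    return status == "Published"
```

The two questions stay separate on purpose. `next_actor("Published", newer_version_needs_changes=True)` returns `"you"`, while `is_installable("Published")` is still `True`, because a newer version that doesn't pass leaves the published one unaffected.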

## MCP connector statuses

Open the connector from the developer portal's list of submissions. A card at the top of the connector's page shows the status, one sentence about it, and the next step when there is one.

A submission doesn't necessarily pass through every status in the table. Anthropic scans each connector submission automatically and, by default, approves it as a Community connector, which you then [publish](/docs/connectors/building/submission#after-you-submit).

Some submissions also get a review from a person. Either the scan or a person can ask for changes or decline a listing. [How Anthropic reviews directory submissions](/docs/directory/publish#prepare-for-review) describes the scan and Verified review.

| Status | What it means | Who acts next |
| :- | :- | :- |
| **Draft** | Nothing has been sent to Anthropic yet. A draft can have a note from Anthropic if it was sent back and saved again. | You |
| **In review** | Anthropic is checking the listing. A reviewer who needs anything emails your primary contact. | Anthropic |
| **Changes requested** | Anthropic left a note. Select **View feedback** on the card to read it, then address it and resubmit. | You |
| **Not approved** | Anthropic's notes say why. Select **View feedback** to read them. You can edit the listing and resubmit. | You |
| **Approved** | Anthropic approved the listing, but it isn't in the directory yet. It goes live when someone who can edit the listing publishes it. If you edit the listing before you publish, it returns to draft for another review. | You. Select **Publish**. |
| **Published** | The connector is live in the directory. If you submitted an edit, the card says whether that edit is in review, and the live listing stays until the edit is approved. | Nobody |

[Manage your directory listing](/docs/connectors/building/managing-your-listing) covers reviewer feedback, listing edits, and the health and usage metrics for a published connector.
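
The connector statuses can be read as a small state machine, which shows why editing before you publish differs from editing after. This is a minimal sketch, not the portal's implementation: the event names, `TRANSITIONS`, and `replay` are hypothetical. It starts from **Approved**.

```python
# Hypothetical state machine for connector statuses. Event names are made up.
TRANSITIONS = {
    # Editing an approved listing before publishing returns it to draft.
    ("Approved", "edit"): "Draft",
    ("Approved", "publish"): "Published",
    # The live listing stays while an edit to it is reviewed.
    ("Published", "edit"): "Published",
}


def replay(events: list[str], status: str = "Approved") -> str:
    """Apply events in order and return the resulting status."""
    for event in events:
        if (status, event) not in TRANSITIONS:
            raise ValueError(f"{event!r} isn't modeled from {status!r}")
        status = TRANSITIONS[(status, event)]
    return status
```

In this model, `replay(["edit"])` returns `"Draft"`, while `replay(["publish", "edit"])` returns `"Published"`.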

## Contact Anthropic about a submission

Check the status first. **Scanning** and **In review** mean Anthropic acts next and nothing is waiting on you. When you need to reach Anthropic, use the channel for your submission's kind:

* **Plugin bundle**: open the plugin in the developer portal, open its menu, and select **Get help** or **Contact Anthropic**. To dispute a decision, see [Appeal a refusal or a rejection](/docs/plugins/submit#appeal-a-refusal-or-a-rejection). You can also email `directory@anthropic.com`, but replies there can be delayed.
* **MCP connector**: email `mcp-review@anthropic.com`.

Include the listing's name, the organization you submitted from, and the status the portal shows.
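
When you use email, a prefilled `mailto:` link is one way to make sure those three details are always present. This is a minimal sketch: the addresses come from the list above, but the function name `contact_link`, the `kind` keys, and the subject and body wording are hypothetical, not a format Anthropic requires.

```python
from urllib.parse import quote, urlencode

# Addresses are from this page; the keys are hypothetical labels.
ADDRESSES = {
    "plugin": "directory@anthropic.com",  # replies can be delayed
    "connector": "mcp-review@anthropic.com",
}


def contact_link(kind: str, listing: str, organization: str, status: str) -> str:
    """Build a mailto: link that carries the listing, organization, and status."""
    # Assumption: this subject and body layout is only an example.
    body = "\r\n".join([
        f"Listing: {listing}",
        f"Organization: {organization}",
        f"Portal status: {status}",
    ])
    fields = {"subject": f"Directory submission: {listing}", "body": body}
    # quote_via=quote encodes spaces as %20 instead of "+".
    return f"mailto:{ADDRESSES[kind]}?{urlencode(fields, quote_via=quote)}"
```

For example, `contact_link("connector", "Example Connector", "Example Org", "In review")` builds a link addressed to `mcp-review@anthropic.com`, where the listing and organization names are placeholders.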

## After your listing is published

A published listing appears in the directory that claude.ai, the Claude desktop and mobile apps, and Cowork share. [Plugin feature support across platforms](/docs/plugins/platform-support) lists which of a plugin's components load on each surface.

A published connector is listed with the **Community** label by default. There's no application for the **Verified** label. [Connector verification](/docs/connectors/verification#list-your-own-connector) explains how a listing becomes Verified and what each label means to people installing it.

## Next steps

* [After publishing](/docs/connectors/building/after-publishing): update your server or plugin, or delist it
* [Submit your plugin](/docs/plugins/submit#after-you-submit-a-plugin): follow each new plugin version through the scan, review, and publishing
* [Manage your directory listing](/docs/connectors/building/managing-your-listing): for a connector, read reviewer feedback, edit the listing, and check its metrics